Resources in MCP let your server expose information that the client can include directly in a prompt, instead of having the model make tool calls to fetch it. Skipping that extra round trip makes resources a more efficient way to give AI models context.

Sequence diagram of resource access: a user types "What's in the @..." in the CLI, our code sends a ReadResourceRequest to the MCP server, and the server returns a ReadResourceResult containing the resource content

The diagram above shows how resources work: when a user types something like "What's in the @...", our code recognizes the mention as a resource request, sends a ReadResourceRequest to the MCP server, and receives a ReadResourceResult containing the resource content.
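
To make the first half of that exchange concrete, here is a minimal sketch that finds "@" mentions and builds the JSON-RPC resources/read message behind each ReadResourceRequest. The docs://documents/{name} URI template, the mention pattern, the file name, and the build_read_requests helper are all hypothetical; your server may use a different scheme.

```python
import re

# Assumption: hypothetical URI template; use whatever your server registers.
URI_TEMPLATE = "docs://documents/{name}"

# Assumption: a mention is "@" at the start of a word (so e-mail addresses are
# skipped), followed by a name that ends in a word character.
MENTION = re.compile(r"(?<!\S)@([\w.-]*\w)")


def build_read_requests(prompt: str) -> list[dict]:
    """Hypothetical helper: one resources/read message per @mention."""
    return [
        {
            "jsonrpc": "2.0",
            "id": request_id,
            "method": "resources/read",
            "params": {"uri": URI_TEMPLATE.format(name=name)},
        }
        for request_id, name in enumerate(MENTION.findall(prompt), start=1)
    ]


requests = build_read_requests("What's in the @report.md?")
print(requests[0]["params"]["uri"])  # docs://documents/report.md
```

In practice the client session builds and sends this message for you, so your code only needs to map each mention to a URI.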

Implementing Resource Reading

To enable resource access in your MCP client, you need to implement a read_resource function. First, add the necessary imports:

python
import json
from typing import Any

from mcp import types
from pydantic import AnyUrl

The core function makes a request to the MCP server and processes the response based on its MIME type:

python
async def read_resource(self, uri: str) -> Any:
    result = await self.session().read_resource(AnyUrl(uri))
    resource = result.contents[0]

    if isinstance(resource, types.TextResourceContents):
        if resource.mimeType == "application/json":
            return json.loads(resource.text)

    return resource.text

Understanding the Response Structure

When you request a resource, the server returns a result with a contents list. We access the first element since we typically only need one resource at a time. The response includes:

  • The actual content (text or data)
  • A MIME type that tells us how to parse the content
  • Other metadata about the resource
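
As a rough illustration of that shape, the sketch below uses a plain dictionary in place of the SDK's result object and pulls those fields out of the first item. The URI, the sample text, and the summarize helper are hypothetical.

```python
# Assumption: made-up sample data shaped like a ReadResourceResult.
result = {
    "contents": [
        {
            "uri": "docs://documents/report.md",  # hypothetical URI
            "mimeType": "text/plain",
            "text": "Sample report body",
        }
    ]
}


def summarize(result: dict) -> dict:
    """Hypothetical helper: describe the first item in the contents list."""
    contents = result["contents"]
    if not contents:
        raise ValueError("The server returned no contents")

    item = contents[0]
    return {
        "uri": item["uri"],
        # The MIME type may be absent, so .get() returns None in that case
        "mime_type": item.get("mimeType"),
        # Text items carry "text"; binary items carry a base64 "blob"
        "kind": "text" if "text" in item else "blob",
    }


print(summarize(result)["kind"])  # text
```

Checking for an empty list first gives a clearer error than the IndexError that contents[0] would otherwise raise.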

Content Type Handling

For text resources, the function checks the MIME type to decide how to process the content:

  • If it's application/json, parse the text as JSON and return the parsed object
  • Otherwise, return the raw text content

This lets a single function handle both structured data (JSON) and plain text documents. Binary resources carry a base64-encoded blob field instead of text, so they need separate handling.
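
One possible extension of this logic is sketched below. It assumes a server might append parameters to the MIME type (for example "application/json; charset=utf-8", which an exact string comparison would miss) and might return binary content. The decode_content helper is hypothetical and works on plain dictionaries rather than the SDK's types.

```python
import base64
import json
from typing import Any


def decode_content(item: dict) -> Any:
    """Hypothetical helper: decode one entry of a contents list."""
    if "blob" in item:
        # Binary contents arrive base64-encoded; return the raw bytes
        return base64.b64decode(item["blob"])

    # Assumption: the MIME type may be missing or carry parameters,
    # so keep only the lowercase part before any ";"
    mime = (item.get("mimeType") or "").split(";")[0].strip().lower()
    if mime == "application/json":
        return json.loads(item["text"])

    # Any other text is returned unchanged
    return item["text"]


parsed = decode_content(
    {"mimeType": "application/json; charset=utf-8", "text": '["a.md", "b.md"]'}
)
print(parsed)  # ['a.md', 'b.md']
```

Because the return type depends on the MIME type, callers should be ready for a parsed JSON value, a string, or bytes.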

Testing Resource Access

Once read_resource is implemented, you can test it through your CLI application. When you type "@" and begin entering a resource name, the application will:

  1. Show available resources in an autocomplete list
  2. Let you select a resource using arrow keys and space
  3. Include the resource content directly in your prompt
  4. Send everything to the AI model without requiring additional tool calls

This is smoother than having the AI model make separate tool calls to fetch document contents. Because the resource content is already part of the initial context, the model can answer questions about it in its first response.
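
To try the idea without a running server, here is a minimal sketch of the step that places resource content in the prompt. FakeClient is a hypothetical stand-in for your MCP client, and the build_prompt helper, the URI, and the resource wrapper tag are assumptions rather than part of MCP.

```python
import asyncio
import json
from typing import Any


class FakeClient:
    """Hypothetical stand-in that serves resources from a dictionary."""

    def __init__(self, resources: dict[str, Any]) -> None:
        self._resources = resources

    async def read_resource(self, uri: str) -> Any:
        return self._resources[uri]


async def build_prompt(client: FakeClient, question: str, uris: list[str]) -> str:
    """Hypothetical helper: put resource content ahead of the user's question."""
    blocks = []
    for uri in uris:
        content = await client.read_resource(uri)
        # Parsed JSON must be turned back into text before it joins the prompt
        if not isinstance(content, str):
            content = json.dumps(content)
        # Assumption: the wrapper tag is just one way to delimit each resource
        blocks.append(f'<resource uri="{uri}">\n{content}\n</resource>')
    return "\n\n".join([*blocks, question])


uri = "docs://documents/report.md"  # hypothetical URI
client = FakeClient({uri: "Sample report body"})
prompt = asyncio.run(build_prompt(client, "What's in the @report.md?", [uri]))
print(prompt)
```

Labeling each block with its URI helps the model tell several included resources apart.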