Prompts in MCP servers let you define pre-built, high-quality instructions that clients can use instead of writing their own prompts from scratch. Think of them as carefully crafted templates that give better results than what users might come up with on their own.

Why Use Prompts?
Here's the key insight: users can already ask Claude to do most tasks directly. For example, a user could type "reformat the report.pdf in markdown" and get decent results. But they'll get much better results if you provide a thoroughly tested, specialized prompt that handles edge cases and follows best practices.
As the MCP server author, you can spend time crafting, testing, and evaluating prompts that work consistently across different scenarios. Users benefit from this expertise without having to become prompt engineering experts themselves.

Building a Format Command
Let's implement a practical example: a format command that converts documents to markdown. Users will type /format doc_id and get back a professionally formatted markdown version of their document.
The workflow looks like this:
- User types / to see available commands
- They select format and specify a document ID
- Claude uses your pre-built prompt to read and reformat the document
- The result is clean markdown with proper headers, lists, and formatting
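
The client's side of the first two steps can be sketched as follows: list the prompts that match what the user has typed, then turn the chosen command into an MCP `prompts/get` request. This is a minimal sketch. The hard-coded `PROMPTS` list stands in for a real `prompts/list` response, the helpers `matching_commands` and `to_request` are hypothetical, and mapping arguments by position is an assumption (real clients may collect them differently).

```python
import shlex

# Assumption: a trimmed stand-in for what the server returns from prompts/list.
PROMPTS = [
    {
        "name": "format",
        "description": "Rewrites the contents of the document in Markdown format.",
        "arguments": [{"name": "doc_id", "required": True}],
    }
]


def matching_commands(text: str) -> list[str]:
    """Hypothetical helper: list commands whose name starts with the typed prefix."""
    prefix = text.removeprefix("/")
    return ["/" + p["name"] for p in PROMPTS if p["name"].startswith(prefix)]


def to_request(text: str, request_id: int = 1) -> dict:
    """Hypothetical helper: turn '/name arg ...' into a JSON-RPC prompts/get request."""
    name, *values = shlex.split(text.removeprefix("/"))
    prompt = next((p for p in PROMPTS if p["name"] == name), None)
    if prompt is None:
        raise ValueError(f"Unknown command: /{name}")

    # Assumption: values are matched to declared arguments by position.
    arg_names = [arg["name"] for arg in prompt["arguments"]]
    if len(values) != len(arg_names):
        raise ValueError(f"/{name} expects arguments: {arg_names}")

    return {
        "jsonrpc": "2.0",
        "id": request_id,
        "method": "prompts/get",
        "params": {"name": name, "arguments": dict(zip(arg_names, values))},
    }


print(matching_commands("/"))  # ['/format']
print(to_request("/format report.pdf")["params"])
```

The slash syntax lives entirely in the client. The server only sees a prompt name and a dictionary of arguments.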

Defining Prompts
Prompts use a decorator pattern similar to tools and resources. The server name passed to FastMCP here is a placeholder; in your project, reuse the server instance that already defines your tools:

    from mcp.server.fastmcp import FastMCP
    from mcp.server.fastmcp.prompts import base
    from pydantic import Field

    # Placeholder name: reuse your existing server instance instead.
    mcp = FastMCP("documents")


    @mcp.prompt(
        name="format",
        description="Rewrites the contents of the document in Markdown format."
    )
    def format_document(
        doc_id: str = Field(description="Id of the document to format")
    ) -> list[base.Message]:
        # The f-string interpolates the document ID supplied by the client.
        prompt = f"""
    Your goal is to reformat a document to be written with markdown syntax.

    The id of the document you need to reformat is:
    <document_id>
    {doc_id}
    </document_id>

    Add in headers, bullet points, tables, etc as necessary. Feel free to add in structure.
    Use the 'edit_document' tool to edit the document. After the document has been reformatted...
    """

        # A single user message carrying the full instructions.
        return [
            base.UserMessage(prompt)
        ]

The function returns a list of messages, which the client receives and sends to Claude. You can include multiple user and assistant messages to create more complex conversation flows.
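
One common use of several messages is a worked example: a sample user request, a sample assistant reply, and then the real request. The sketch below builds such a list as plain dictionaries in the shape MCP uses for text prompt messages, so it runs without the SDK. The helpers `text_message` and `format_with_example` and the sample shopping list are hypothetical.

```python
def text_message(role: str, text: str) -> dict:
    """Hypothetical helper: one MCP prompt message with text content."""
    return {"role": role, "content": {"type": "text", "text": text}}


def format_with_example(doc_id: str) -> list[dict]:
    """Hypothetical prompt: show one worked example before the real request."""
    return [
        # Made-up example input and output, included only to demonstrate the style.
        text_message("user", "Reformat this as markdown: Shopping: milk, eggs"),
        text_message("assistant", "# Shopping\n\n- milk\n- eggs"),
        # The real request, with the document ID interpolated.
        text_message(
            "user",
            "Reformat this document in the same style:\n"
            f"<document_id>\n{doc_id}\n</document_id>",
        ),
    ]


messages = format_with_example("report.pdf")
print([m["role"] for m in messages])  # ['user', 'assistant', 'user']
```

Inside a decorated prompt function, `base.UserMessage` and `base.AssistantMessage` express the same two roles.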

Testing Your Prompts
Use the MCP Inspector to test your prompts before deploying them.

The inspector shows you exactly what messages will be sent to Claude, including how variables get interpolated into your prompt template. This lets you verify the prompt looks correct before users start relying on it.
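
The same interpolation check can also be automated so it runs on every change. This minimal sketch assumes the prompt text is built in a separate function; `build_format_prompt` (with shortened wording) and `find_problems` are hypothetical names, not part of the SDK. It flags two easy mistakes: an ID that is missing from its tags, and a placeholder left unfilled because the `f` prefix was forgotten.

```python
import re


def build_format_prompt(doc_id: str) -> str:
    """Hypothetical helper: a shortened version of the format prompt text."""
    return f"""Reformat this document with markdown syntax:
<document_id>
{doc_id}
</document_id>"""


def find_problems(prompt: str, doc_id: str) -> list[str]:
    """Hypothetical check: return a description of each interpolation problem found."""
    problems = []

    # The ID should be exactly what appears between the tags.
    match = re.search(r"<document_id>\s*(.*?)\s*</document_id>", prompt, re.DOTALL)
    if match is None or match.group(1) != doc_id:
        problems.append("document ID not found inside tags")

    # A literal {name} usually means the string was never interpolated.
    if re.search(r"\{\w+\}", prompt):
        problems.append("unfilled placeholder")

    return problems


good = find_problems(build_format_prompt("report.pdf"), "report.pdf")
bad = find_problems("<document_id>{doc_id}</document_id>", "report.pdf")
print(good)  # []
print(bad)
```

A check like this only confirms the prompt text is well formed. Judging the quality of Claude's output still requires running the prompt against real documents.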

Key Benefits
- Consistency - Every request starts from the same tested instructions, so results are more reliable
- Expertise - You can encode domain knowledge into prompts
- Reusability - Multiple client applications can use the same prompts
- Maintenance - Update prompts in one place to improve all clients
Prompts work best when they're specialized for your MCP server's domain. A document management server might have prompts for formatting, summarizing, or analyzing documents. A data analysis server might have prompts for generating reports or visualizations.
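
For a document server, related prompts often differ only in the task description, so one option is to share a single template. In this sketch the `TASKS` wording, the `TEMPLATE` layout, and the `render` helper are all assumptions for illustration.

```python
# Assumption: example task wording for a document management server.
TASKS = {
    "format": "Reformat the document using markdown syntax.",
    "summarize": "Summarize the document in a few bullet points.",
    "analyze": "Identify the main claims in the document and the evidence for each.",
}

# Assumption: a shared layout; editing it changes every prompt at once.
TEMPLATE = "{task}\n\n<document_id>\n{doc_id}\n</document_id>"


def render(name: str, doc_id: str) -> str:
    """Hypothetical helper: build the prompt text for one named task."""
    if name not in TASKS:
        raise ValueError(f"Unknown prompt: {name}")
    return TEMPLATE.format(task=TASKS[name], doc_id=doc_id)


print(render("summarize", "report.pdf"))
```

Each task would still be registered under its own prompt name, so clients can list and select it separately.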
The goal is to provide prompts that are so well-crafted and tested that users prefer them over writing their own instructions from scratch.