Building an MCP server becomes much simpler when you use the official Python SDK. Instead of writing JSON schemas by hand, you define tools as decorated Python functions and let the SDK generate the schemas and register the tools for you.

Figure: Our MCP server's read and update tools connected to four files: document.pdf, spreadsheet.xlsx, report.txt, and spec.md.

In this example, we're creating a document management server with two core tools: one to read documents and another to update them. All documents live in memory in a single dictionary that maps document IDs to their content, so any edits are lost when the server stops.

Getting the Project

The lessons in this course build on a small starter project, a command-line chatbot with an MCP client and an MCP server. Download cli_project.zip from the Downloads section at the end of this lesson and extract it to your preferred development directory. Open your code editor in the project folder.

The project includes a README file with setup instructions. Add your Anthropic API key to the .env file. Then install dependencies using either uv (recommended) or pip. The project uses version 1 of the MCP Python SDK, and its setup installs that version for you. If you set up your own project, install "mcp[cli]<2". Version 2 renamed FastMCP to MCPServer, so the import below fails on it.
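If you're not sure which SDK version your environment has, a quick check can save some debugging. This is a minimal sketch using only the standard library. The helper names is_v1 and check_mcp are hypothetical and not part of the starter project, and it assumes the major version is the first dot-separated number.

```python
from importlib.metadata import PackageNotFoundError, version


def is_v1(version_string: str) -> bool:
    """Hypothetical helper: True when the major version is 1."""
    # Assumption: the major version is the text before the first dot.
    return version_string.split(".")[0] == "1"


def check_mcp() -> str:
    """Hypothetical helper: describe the installed mcp package."""
    try:
        installed = version("mcp")
    except PackageNotFoundError:
        return 'mcp is not installed; install "mcp[cli]<2"'
    if is_v1(installed):
        return f"mcp {installed} is in the version 1 series this lesson uses"
    return f'mcp {installed} is not version 1; install "mcp[cli]<2"'


if __name__ == "__main__":
    print(check_mcp())
```

Run it with the same interpreter or virtual environment you use for the project, since each environment can have a different version installed.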

Setting Up the MCP Server

The MCP Python SDK makes server creation straightforward. Open mcp_server.py. It already initializes a server with just one line. The tools below also need the Field import:

python
from mcp.server.fastmcp import FastMCP
from pydantic import Field

# Create a server named "DocumentMCP" that logs only errors
mcp = FastMCP("DocumentMCP", log_level="ERROR")

Your documents can be stored in a simple dictionary structure:

python
docs = {
    "deposition.md": "This deposition covers the testimony of Angela Smith, P.E.",
    "report.pdf": "The report details the state of a 20m condenser tower.",
    "financials.docx": "These financials outline the project's budget and expenditures.",
    "outlook.pdf": "This document presents the projected future performance of the system.",
    "plan.md": "The plan outlines the steps for the project's implementation.",
    "spec.txt": "These specifications define the technical requirements for the equipment.",
}

Tool Definition with Decorators

The SDK uses decorators to define tools. You describe each argument with a Python type hint and a field description, and the SDK turns the function signature into the JSON schema that tells Claude how to call the tool.
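To see how a signature can become a schema, here's a simplified sketch using only the standard library. It is not the SDK's implementation: it swaps in Annotated strings for Pydantic's Field descriptions and handles only four basic types. The names build_schema, JSON_TYPES, and preview_document are hypothetical.

```python
import inspect
import json
from typing import Annotated, get_args, get_type_hints

# Assumption: only these four Python types need to be mapped.
JSON_TYPES = {str: "string", int: "integer", float: "number", bool: "boolean"}


def build_schema(func) -> dict:
    """Hypothetical helper: build a JSON schema from a function signature."""
    hints = get_type_hints(func, include_extras=True)
    properties, required = {}, []
    for name, param in inspect.signature(func).parameters.items():
        # Each hint is expected to be Annotated[type, "description"].
        py_type, description = get_args(hints[name])
        properties[name] = {"type": JSON_TYPES[py_type], "description": description}
        # Parameters without a default value are required.
        if param.default is inspect.Parameter.empty:
            required.append(name)
    return {"type": "object", "properties": properties, "required": required}


def preview_document(
    doc_id: Annotated[str, "Id of the document to preview"],
    length: Annotated[int, "Number of characters to return"] = 20,
) -> str:
    """Hypothetical tool, used here only for its signature."""
    return doc_id[:length]


schema = build_schema(preview_document)
print(json.dumps(schema, indent=2))
```

Here doc_id ends up in the required list and length does not, because length has a default. The schema the SDK produces may include extra fields, such as titles.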

Creating a Document Reader Tool

The first tool reads document contents by ID. Here's the complete implementation:

python
@mcp.tool(
    name="read_doc_contents",
    description="Read the contents of a document and return it as a string."
)
def read_document(
    doc_id: str = Field(description="Id of the document to read")
):
    # Reject unknown IDs with a clear message instead of a bare KeyError
    if doc_id not in docs:
        raise ValueError(f"Doc with id {doc_id} not found")

    return docs[doc_id]

The decorator specifies the tool name and description, while the function parameters define the required arguments. The Field class from Pydantic provides argument descriptions that help Claude understand what each parameter expects.
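Notice that the tool name (read_doc_contents) differs from the function name (read_document). This rough sketch shows why that works: the decorator stores the function under the tool name, and a call looks it up by that name. The tool decorator and registry dictionary here are hypothetical stand-ins for what the SDK manages internally, and the incoming call is assumed to be a dictionary with a name and arguments.

```python
docs = {"plan.md": "The plan outlines the steps for the project's implementation."}

# Hypothetical stand-in for the SDK's internal tool registry.
registry = {}


def tool(name: str, description: str):
    """Hypothetical decorator: record a function under a tool name."""
    def register(func):
        registry[name] = {"description": description, "func": func}
        return func
    return register


@tool(
    name="read_doc_contents",
    description="Read the contents of a document and return it as a string.",
)
def read_document(doc_id: str) -> str:
    if doc_id not in docs:
        raise ValueError(f"Doc with id {doc_id} not found")
    return docs[doc_id]


# Assumed shape of an incoming call: the tool name plus its arguments.
call = {"name": "read_doc_contents", "arguments": {"doc_id": "plan.md"}}

# Look up the function by tool name and pass the arguments as keywords.
result = registry[call["name"]]["func"](**call["arguments"])
print(result)
```

Because the lookup uses the tool name, you can rename the Python function without changing the name Claude calls.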

Building a Document Editor Tool

The second tool performs simple find-and-replace operations on documents:

python
@mcp.tool(
    name="edit_document",
    description="Edit a document by replacing a string in the document's content with a new string."
)
def edit_document(
    doc_id: str = Field(description="Id of the document that will be edited"),
    old_str: str = Field(description="The text to replace. Must match exactly, including whitespace."),
    new_str: str = Field(description="The new text to insert in place of the old text.")
):
    if doc_id not in docs:
        raise ValueError(f"Doc with id {doc_id} not found")

    # Replace every occurrence of old_str and store the updated text
    docs[doc_id] = docs[doc_id].replace(old_str, new_str)

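This tool takes three parameters: the document ID, the text to find, and the replacement text. It raises an error for a missing document, then calls Python's string replace method. That method changes every occurrence of the old text, and it leaves the document unchanged without an error if the old text isn't found.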
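A silent no-op or an unintended extra match can be hard for Claude to notice. One possible refinement, sketched here without the decorator so it runs on its own, is to require exactly one match. The name edit_document_strict is hypothetical, and the exactly-one-match rule is a design assumption rather than part of the starter project.

```python
docs = {"report.pdf": "The report details the state of a 20m condenser tower."}


def edit_document_strict(doc_id: str, old_str: str, new_str: str) -> str:
    """Hypothetical variant: edit only when old_str matches exactly once."""
    if doc_id not in docs:
        raise ValueError(f"Doc with id {doc_id} not found")

    # Assumption: zero matches and multiple matches are both treated as errors.
    matches = docs[doc_id].count(old_str)
    if matches != 1:
        raise ValueError(f"Expected exactly 1 match for {old_str!r}, found {matches}")

    docs[doc_id] = docs[doc_id].replace(old_str, new_str)
    # Return the new text so the caller can confirm the edit.
    return docs[doc_id]


updated = edit_document_strict("report.pdf", "20m", "25m")
print(updated)  # The report details the state of a 25m condenser tower.
```

Returning the updated text also gives Claude a result to check, instead of an empty response.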

Key Benefits of the SDK Approach

  • No manual JSON schema writing required
  • Type hints provide automatic validation
  • Clear parameter descriptions help Claude understand tool usage
  • Error handling integrates naturally with Python exceptions
  • Tool registration happens automatically through decorators
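The validation and error-handling points can be illustrated with a small sketch. It swaps in a plain isinstance check for the Pydantic validation the SDK relies on, and it assumes every argument is required. The call_tool helper and its two-key result dictionary are hypothetical simplifications, not the SDK's result format.

```python
from typing import get_type_hints

docs = {"plan.md": "The plan outlines the steps for the project's implementation."}


def read_document(doc_id: str) -> str:
    if doc_id not in docs:
        raise ValueError(f"Doc with id {doc_id} not found")
    return docs[doc_id]


def call_tool(func, arguments: dict) -> dict:
    """Hypothetical helper: validate arguments, then turn errors into results."""
    try:
        for name, expected in get_type_hints(func).items():
            if name == "return":
                continue
            # Assumption: every argument is required and hinted with a plain class.
            if not isinstance(arguments.get(name), expected):
                raise TypeError(f"{name} must be {expected.__name__}")
        return {"is_error": False, "text": str(func(**arguments))}
    except Exception as exc:
        # Report the failure to the caller instead of letting it propagate.
        return {"is_error": True, "text": str(exc)}


ok = call_tool(read_document, {"doc_id": "plan.md"})
bad_type = call_tool(read_document, {"doc_id": 7})
missing = call_tool(read_document, {"doc_id": "missing.md"})

print(bad_type["text"])  # doc_id must be str
print(missing["text"])  # Doc with id missing.md not found
```

The tool function stays ordinary Python: it raises an exception, and the surrounding layer turns that into a message the caller can act on.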

The MCP Python SDK turns tool creation from a schema-writing exercise into plain Python function definitions. Because each schema is generated from the function signature, the tool specification Claude receives stays in sync with your code as the server changes.

Downloads

  • Starter project (cli_project.zip)

    The chatbot project you build on for the rest of this course.

  • Completed project (cli_project_COMPLETE.zip)

    The finished version, for checking your work.
