Claude Academy
Quiz 1 of 1 · Introduction to Model Context Protocol
Final assessment on MCP
Quiz · 5 min

Introduction
  Introducing MCP
  MCP clients

Hands-on with MCP servers
  Defining tools with MCP
  The server inspector

Connecting with MCP clients
  Implementing a client
  Defining resources
  Accessing resources
  Defining prompts
  Prompts in the client

Assessment and wrap-up
  Final assessment on MCP · Quiz
  MCP review

Completion badge