Now that our MCP server is working, it's time to build the client side. The client lets our application code communicate with the MCP server and use the tools it exposes.

Understanding the Client Architecture

In most real-world projects, you'll implement either an MCP client or an MCP server, not both. We're building both in this project so you can see how they work together.

Diagram noting that a project normally implements either an MCP client or an MCP server; our project implements both, showing the MCP client inside our server connected to the MCP server

Our client code in mcp_client.py consists of two main components:

  • MCP Client - A custom class we create to make using the session easier
  • Client Session - The actual connection to the server (part of the MCP Python SDK)

Diagram of mcp_client.py containing the MCP Client, a custom class we author to make using the session easier, and the Client Session, the actual connection to the MCP server

The client session requires careful resource management: the connection has to be closed when we're done, even if an error occurs along the way. That's why we wrap the session in our own class, which handles the cleanup automatically.
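
Here's a minimal sketch of how a wrapper like this might guarantee cleanup, assuming it tracks its resources with Python's AsyncExitStack. SketchClient, resource, events, and demo are hypothetical names, and resource is only a stand-in for the real connection objects so the example runs without a server.

```python
import asyncio
from contextlib import AsyncExitStack, asynccontextmanager

events = []  # Hypothetical log that records the open/close order


@asynccontextmanager
async def resource(name):
    # Hypothetical stand-in for a transport or the SDK's client session
    events.append(f"open {name}")
    try:
        yield name
    finally:
        events.append(f"close {name}")


class SketchClient:
    # Hypothetical wrapper; assumes AsyncExitStack manages the resources
    def __init__(self):
        self._stack = AsyncExitStack()
        self._session = None

    async def __aenter__(self):
        try:
            await self._stack.enter_async_context(resource("transport"))
            self._session = await self._stack.enter_async_context(
                resource("session")
            )
        except BaseException:
            # Close anything that opened before the failure
            await self._stack.aclose()
            raise
        return self

    async def __aexit__(self, exc_type, exc, tb):
        # Closes resources in reverse order of opening
        await self._stack.aclose()
        self._session = None

    def session(self):
        if self._session is None:
            raise ConnectionError("Client is not connected")
        return self._session


async def demo():
    try:
        async with SketchClient() as client:
            client.session()
            raise RuntimeError("Something failed mid-request")
    except RuntimeError:
        pass  # Cleanup has already run by the time we get here


asyncio.run(demo())
print(events)
# ['open transport', 'open session', 'close session', 'close transport']
```

The session closes before the transport it depends on, and both close despite the exception, so code using the wrapper only needs an async with block.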

How the Client Fits Into Our Application

Remember our application flow diagram? Our code relies on the client to interact with the MCP server at two key points:

Sequence diagram of the application flow with callouts highlighting where our CLI code uses the client to get a list of tools to pass to Claude and where it uses the client to call a tool

Our CLI code uses the client to:

  • Get a list of available tools to send to Claude
  • Execute tools when Claude requests them

Implementing Core Client Functions

We need to implement two essential functions: list_tools() and call_tool().

List Tools Function

This function gets all available tools from the MCP server:

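```python
from mcp import types  # At the top of mcp_client.py

# MCPClient method: ask the server for its tools and unwrap the list
async def list_tools(self) -> list[types.Tool]:
    result = await self.session().list_tools()
    return result.tools
```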

We access our session (the connection to the server), call its built-in list_tools() method, and return the list of tools from the result.
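
Before these tools go to Claude, they typically need to be turned into plain dictionaries. The sketch below assumes each MCP tool exposes name, description, and inputSchema, and that Claude expects name, description, and input_schema; check both against the versions you have installed. The Tool dataclass is a stand-in for types.Tool, and to_claude_tools is hypothetical.

```python
from dataclasses import dataclass
from typing import Optional


@dataclass
class Tool:
    # Stand-in for types.Tool; these field names are assumptions
    name: str
    description: Optional[str]
    inputSchema: dict


def to_claude_tools(tools: list) -> list:
    # Hypothetical helper: one dictionary per tool, renaming the schema key
    return [
        {
            "name": tool.name,
            "description": tool.description or "",  # Avoid sending None
            "input_schema": tool.inputSchema,
        }
        for tool in tools
    ]


tools = [
    Tool(
        name="read_doc_contents",
        description="Read a document",  # Placeholder description
        inputSchema={
            "type": "object",
            "properties": {"doc_id": {"type": "string"}},
            "required": ["doc_id"],
        },
    )
]
claude_tools = to_claude_tools(tools)
print(claude_tools[0]["name"])  # read_doc_contents
```

The schema itself passes through unchanged, so the server remains the single place where each tool's inputs are defined.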

Call Tool Function

This function executes a specific tool on the server:

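```python
# MCPClient method; needs `from mcp import types` at the top of the file
async def call_tool(
    self, tool_name: str, tool_input: dict
) -> types.CallToolResult | None:
    # Forward the tool name and its arguments to the server
    return await self.session().call_tool(tool_name, tool_input)
```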

We pass the tool name and input parameters (provided by Claude) to the server and return the result.
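
The result is a structured object rather than a plain string, so the calling code usually has to unpack it. Here's one way that might look, assuming the result has a content list of typed blocks and an isError flag. The two dataclasses are stand-ins for the SDK types, and result_to_text is a hypothetical helper.

```python
from dataclasses import dataclass
from typing import Optional


@dataclass
class ContentBlock:
    # Stand-in for one content block; field names are assumptions
    type: str
    text: str = ""


@dataclass
class CallToolResult:
    # Stand-in for types.CallToolResult; field names are assumptions
    content: list
    isError: bool = False


def result_to_text(result: Optional[CallToolResult]) -> tuple:
    # Hypothetical helper that returns (text, is_error)
    if result is None:
        # The return annotation allows None, so treat it as a failure
        return "Tool returned no result", True
    # Keep only text blocks; other block types are skipped in this sketch
    text = "\n".join(b.text for b in result.content if b.type == "text")
    return text, result.isError


result = CallToolResult(content=[ContentBlock("text", "placeholder text")])
print(result_to_text(result))  # ('placeholder text', False)
```

Returning the error flag alongside the text lets your application tell Claude that a tool failed instead of passing the error message off as a normal result.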

Testing the Client

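The client file includes a simple test harness at the bottom. Have it call one of your new methods and print the result. A script can only use async with inside an async function, so the call goes in one (main is an assumed name; use whatever your harness defines):

```python
import asyncio

async def main():  # Assumed name for the harness function
    # The context manager connects on entry and cleans up on exit
    async with MCPClient(command="uv", args=["run", "mcp_server.py"]) as client:
        result = await client.list_tools()
        print(result)

if __name__ == "__main__":
    asyncio.run(main())
```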

Then run the file directly to verify everything works:

```shell
uv run mcp_client.py
```

This connects to your MCP server and prints the available tools. You should see each tool definition, including its description and input schema.
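
The raw output can be hard to scan, so you might print a one-line summary per tool instead. This sketch assumes each tool has name, description, and an inputSchema in JSON Schema form; summarize_tools is hypothetical.

```python
from types import SimpleNamespace


def summarize_tools(tools) -> list:
    # Hypothetical helper: format each tool as name(params): description
    lines = []
    for tool in tools:
        properties = tool.inputSchema.get("properties", {})
        required = set(tool.inputSchema.get("required", []))
        # Mark optional parameters with a trailing question mark
        params = ", ".join(
            name if name in required else f"{name}?" for name in properties
        )
        lines.append(f"{tool.name}({params}): {tool.description}")
    return lines


# Sample standing in for one entry of client.list_tools()
sample = SimpleNamespace(
    name="read_doc_contents",
    description="Read the contents of a document and return it as a string.",
    inputSchema={
        "properties": {"doc_id": {"type": "string"}},
        "required": ["doc_id"],
    },
)
print(summarize_tools([sample])[0])
# read_doc_contents(doc_id): Read the contents of a document and return it as a string.
```

In the harness, you could pass the list returned by list_tools() to this helper and print each line.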

Putting It All Together

Once the client functions are implemented, you can test the complete flow by running your main application:

```shell
uv run main.py
```

Try asking:

What are the contents of the report.pdf document?

Here's what happens behind the scenes:

  1. Your application uses the client to get available tools
  2. These tools are sent to Claude along with your question
  3. Claude decides to use the read_doc_contents tool
  4. Your application uses the client to execute that tool
  5. The result is sent back to Claude, which uses it to respond to you
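
These five steps can be sketched as a small loop. FakeClient, fake_claude, answer, and max_turns are hypothetical, and each reply is simplified to a single content block rather than Claude's full API response; they're only here so the flow runs on its own.

```python
import asyncio


class FakeClient:
    # Hypothetical stand-in for MCPClient with the same two methods
    docs = {"report.pdf": "placeholder text"}

    async def list_tools(self):
        return ["read_doc_contents"]

    async def call_tool(self, tool_name, tool_input):
        return self.docs[tool_input["doc_id"]]


def fake_claude(messages, tools):
    # Hypothetical model: requests the tool first, then answers from its output
    last = messages[-1]
    if isinstance(last["content"], str) and "read_doc_contents" in tools:
        return {
            "type": "tool_use",
            "id": "placeholder_id",
            "name": "read_doc_contents",
            "input": {"doc_id": "report.pdf"},
        }
    return {
        "type": "text",
        "text": f"The document says: {last['content'][0]['content']}",
    }


async def answer(client, model, question, max_turns=5):
    tools = await client.list_tools()  # Step 1: get the available tools
    messages = [{"role": "user", "content": question}]
    for _ in range(max_turns):
        # Steps 2 and 3: send the tools and messages; the model picks an action
        reply = model(messages, tools)
        if reply["type"] == "text":
            return reply["text"]
        # Step 4: execute the requested tool through the client
        output = await client.call_tool(reply["name"], reply["input"])
        # Step 5: record the request and its result for the next model call
        messages.append({"role": "assistant", "content": [reply]})
        messages.append(
            {
                "role": "user",
                "content": [
                    {
                        "type": "tool_result",
                        "tool_use_id": reply["id"],
                        "content": output,
                    }
                ],
            }
        )
    raise RuntimeError("Too many tool calls without a final answer")


question = "What are the contents of the report.pdf document?"
reply_text = asyncio.run(answer(FakeClient(), fake_claude, question))
print(reply_text)  # The document says: placeholder text
```

A loop fits better than a single pass because Claude may request more than one tool before it answers, and the turn limit keeps that from running forever.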

The client is the bridge between your application logic and the MCP server: your code calls list_tools() and call_tool(), and the client takes care of the connection and its cleanup.