Model Context Protocol (MCP) is a communication layer that provides Claude with context and tools without requiring you to write a lot of tedious integration code. Think of it as a way to shift the burden of defining and executing tools from your server to specialized MCP Servers.

[Figure: Our server's MCP Client connects to two MCP Servers. Each one holds tools, prompts, and resources and calls an outside service.]

When you first encounter MCP, you'll see diagrams showing the basic architecture: an MCP Client (running inside your server) connects to MCP Servers that contain tools, prompts, and resources. Each MCP Server acts as an interface to some outside service.
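
One way to picture this layout is as a small data model. The sketch below is only an illustration of who holds what: the MCPServer and MCPClient classes, the service_for_tool method, and the list_buckets tool name are hypothetical and are not part of any MCP SDK.

```python
from dataclasses import dataclass, field


@dataclass
class MCPServer:
    """Hypothetical stand-in for an MCP Server that fronts one outside service."""
    service: str
    tools: list[str] = field(default_factory=list)
    prompts: list[str] = field(default_factory=list)
    resources: list[str] = field(default_factory=list)


@dataclass
class MCPClient:
    """Hypothetical client living inside your server. It defines no tools itself."""
    servers: list[MCPServer]

    def service_for_tool(self, name: str) -> str:
        # Return the outside service behind the first server that offers this tool.
        for server in self.servers:
            if name in server.tools:
                return server.service
        raise KeyError(f"no connected server offers {name!r}")


client = MCPClient(servers=[
    MCPServer("GitHub", tools=["get_repos", "search_issues"]),
    MCPServer("AWS", tools=["list_buckets"]),  # hypothetical tool name
])

print(client.service_for_tool("get_repos"))  # prints GitHub
```

This is a simplification: the MCP specification describes an application creating one client per server connection, but the division of responsibilities is the same.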

The Problem MCP Solves

Let's say you're building a chat interface where users can ask Claude about their GitHub data. A user might ask "What open pull requests are there across all my repositories?" To handle this, Claude needs tools to access GitHub's API.

[Figure: Mockup of the sample chat app, showing the user question quoted above, an AI reply displayed as three dots, and a Send button.]

GitHub's API covers a huge range of features: repositories, pull requests, issues, projects, and much more. Without MCP, you'd need to write a tool schema and a matching function for every GitHub operation you want Claude to use.

[Figure: Our server holding eight GitHub tools, such as get_repos and search_issues, each with its own schema and function.]

This means writing, testing, and maintaining all of that integration code yourself: a lot of effort up front, and an ongoing burden afterward.
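
To get a feel for the cost, here is roughly what a single hand-written tool might look like. It is a minimal sketch that assumes search_issues takes one query string and calls GitHub's issue search endpoint. The fetch_json helper, the fetch parameter, and the TOOLS table are hypothetical names, and authentication, pagination, and rate limiting are left out.

```python
import json
import urllib.parse
import urllib.request

# Part 1: the schema that tells Claude the tool exists and what input it takes.
SEARCH_ISSUES_SCHEMA = {
    "name": "search_issues",
    "description": "Search GitHub issues and pull requests.",
    "input_schema": {
        "type": "object",
        "properties": {
            "query": {"type": "string", "description": "A GitHub search query."},
        },
        "required": ["query"],  # assumption: a single query argument
    },
}


def fetch_json(url: str):
    """Hypothetical helper: GET a URL and decode the JSON body (no auth)."""
    request = urllib.request.Request(url, headers={"Accept": "application/vnd.github+json"})
    with urllib.request.urlopen(request, timeout=10) as response:
        return json.load(response)


# Part 2: the function your server runs when Claude asks for the tool.
def search_issues(query: str, fetch=fetch_json) -> list[str]:
    url = "https://api.github.com/search/issues?" + urllib.parse.urlencode({"q": query})
    # Only the first page of results is read here.
    return [item["title"] for item in fetch(url)["items"]]


# Hypothetical registry: every additional tool needs its own schema and function pair.
TOOLS = {"search_issues": (SEARCH_ISSUES_SCHEMA, search_issues)}
```

A query such as "is:pr is:open user:YOUR_USERNAME" would go a long way toward answering the pull request question, but this is just one tool out of the many you would have to build.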

How MCP Works

MCP shifts this burden by moving tool definitions and execution from your server to dedicated MCP Servers. Instead of you authoring all those GitHub tools, an MCP Server for GitHub provides them.

[Figure: Our server holds the get_repos tool with its "schema" and "fn", and exchanges messages with an empty MCP Server and with Claude.]

The MCP Server wraps GitHub's functionality and exposes it as a standardized set of tools. Your application connects to this MCP Server, asks which tools it offers, and sends it requests to run them, instead of implementing everything from scratch.
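
Under the hood, MCP messages are JSON-RPC 2.0, with methods such as tools/list and tools/call. The sketch below shows what that exchange might look like from your application's side. The ToyClient class, the in-process toy_github_server function, and its canned reply are hypothetical, and the initialization handshake and real transport are skipped.

```python
import itertools
import json


def toy_github_server(message: str) -> str:
    """Hypothetical in-process stand-in for a real GitHub MCP Server."""
    request = json.loads(message)
    reply = {"jsonrpc": "2.0", "id": request["id"]}
    if request["method"] == "tools/list":
        reply["result"] = {"tools": [{
            "name": "get_repos",
            "description": "List repositories.",
            "inputSchema": {"type": "object", "properties": {}},
        }]}
    elif request["method"] == "tools/call":
        # Canned placeholder text; a real server would query GitHub here.
        reply["result"] = {"content": [{"type": "text", "text": "repo-a, repo-b"}]}
    else:
        reply["error"] = {"code": -32601, "message": "Method not found"}
    return json.dumps(reply)


class ToyClient:
    """Hypothetical client: it knows the message format but nothing about GitHub."""

    def __init__(self, send):
        self._send = send
        self._ids = itertools.count(1)  # each request gets a unique id

    def request(self, method: str, params: dict) -> dict:
        message = {"jsonrpc": "2.0", "id": next(self._ids), "method": method, "params": params}
        reply = json.loads(self._send(json.dumps(message)))
        if "error" in reply:
            raise RuntimeError(reply["error"]["message"])
        return reply["result"]


client = ToyClient(toy_github_server)

# Step 1: discover the tools instead of defining them.
tools = client.request("tools/list", {})["tools"]
print([tool["name"] for tool in tools])  # prints ['get_repos']

# Step 2: ask the server to execute one.
result = client.request("tools/call", {"name": "get_repos", "arguments": {}})
print(result["content"][0]["text"])  # prints repo-a, repo-b
```

Notice that the client contains no GitHub-specific code, so the same two requests would work against an MCP Server for any other service.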

MCP Servers Explained

MCP Servers provide access to data or functionality implemented by outside services. They act as specialized interfaces that expose tools, prompts, and resources in a standardized way.

[Figure: Our server exchanges messages with both Claude and a GitHub MCP Server, whose get_repos tool (a schema and a function) calls GitHub.]

In our GitHub example, the MCP Server for GitHub contains tools like get_repos() and connects directly to GitHub's API. Your server communicates with the MCP server, which handles all the GitHub-specific implementation details.
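
As a rough sketch of the server's side of that arrangement, the code below keeps both the get_repos schema and the GitHub request inside one class. It assumes get_repos takes a username and lists that user's public repositories. The GitHubServer class, its method names, and fetch_json are hypothetical, and this is not how any official GitHub MCP Server is written.

```python
import json
import urllib.parse
import urllib.request


def fetch_json(url: str):
    """Hypothetical helper: GET a URL and decode the JSON body (no auth)."""
    request = urllib.request.Request(url, headers={"Accept": "application/vnd.github+json"})
    with urllib.request.urlopen(request, timeout=10) as response:
        return json.load(response)


class GitHubServer:
    """Hypothetical core of an MCP Server: it owns the schema and the function."""

    def __init__(self, fetch=fetch_json):
        self._fetch = fetch

    def list_tools(self) -> list[dict]:
        # The schema half of the tool, as clients would see it.
        return [{
            "name": "get_repos",
            "description": "List a user's public repositories.",
            "inputSchema": {
                "type": "object",
                "properties": {"username": {"type": "string"}},  # assumed argument
                "required": ["username"],
            },
        }]

    def call_tool(self, name: str, arguments: dict) -> dict:
        if name != "get_repos":
            raise ValueError(f"unknown tool: {name}")
        try:
            text, is_error = "\n".join(self._get_repos(**arguments)), False
        except OSError as error:
            # urllib network and HTTP errors are OSError subclasses; report them as a tool error.
            text, is_error = f"GitHub request failed: {error}", True
        return {"content": [{"type": "text", "text": text}], "isError": is_error}

    def _get_repos(self, username: str) -> list[str]:
        # The function half: the only place that knows GitHub's URL and response format.
        user = urllib.parse.quote(username, safe="")
        repos = self._fetch(f"https://api.github.com/users/{user}/repos")
        return [repo["full_name"] for repo in repos]
```

If GitHub changes an endpoint, only _get_repos has to change, and that change belongs to whoever maintains the MCP Server rather than to your application.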

Common Questions

Who authors MCP Servers?

Anyone can create an MCP Server. Often, service providers publish their own official implementations. For example, AWS might release an official MCP Server with tools for its various services.

How is this different from calling APIs directly?

MCP Servers come with tool schemas and functions already defined for you. If you call an API directly, you have to author those schemas and functions yourself so that Claude can use them. MCP saves you that implementation work.
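
In practice, the work left on your side can be as small as renaming a field: MCP tool definitions use inputSchema, while Claude's tool definitions use input_schema. Here is a minimal sketch of that conversion, assuming you have already fetched the server's tool list. The to_claude_tool helper and the sample definition are hypothetical.

```python
def to_claude_tool(mcp_tool: dict) -> dict:
    """Hypothetical helper: reshape an MCP tool definition for Claude."""
    return {
        "name": mcp_tool["name"],
        "description": mcp_tool.get("description", ""),  # fall back if the server omits it
        "input_schema": mcp_tool["inputSchema"],
    }


# Hypothetical sample of what an MCP Server might report; you did not author this schema.
mcp_tools = [{
    "name": "get_repos",
    "description": "List a user's repositories.",
    "inputSchema": {
        "type": "object",
        "properties": {"username": {"type": "string"}},
        "required": ["username"],
    },
}]

claude_tools = [to_claude_tool(tool) for tool in mcp_tools]
```

The same few lines apply whether the server offers one tool or a hundred.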

Isn't MCP just the same as tool use?

This is a common misconception. MCP Servers and tool use are different but complementary concepts. Tool use is how Claude decides to call a tool and receives its result, while an MCP Server is a source of ready-made tools for Claude to call. The key difference is who does the work: with MCP, someone else has already implemented the tools for you.
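
The two concepts meet at one point in your code: Claude emits a tool_use block, and your server has to answer with a tool_result block. The sketch below shows one way that handoff could look when an MCP Server does the execution. The handle_tool_use function, the call_tool callback, and the sample values are hypothetical, and only text results are handled.

```python
def handle_tool_use(block: dict, call_tool) -> dict:
    """Hypothetical bridge between tool use (Claude) and MCP (the tool provider)."""
    # MCP side: forward the call. The implementation lives in the MCP Server.
    result = call_tool(block["name"], block["input"])
    text = "\n".join(part["text"] for part in result["content"] if part["type"] == "text")

    # Tool use side: package the output so Claude can match it to its request.
    return {
        "type": "tool_result",
        "tool_use_id": block["id"],
        "content": text,
        "is_error": result.get("isError", False),
    }


def fake_call_tool(name: str, arguments: dict) -> dict:
    """Hypothetical stand-in for sending a tools/call request to an MCP Server."""
    return {"content": [{"type": "text", "text": f"ran {name}"}]}


# Hypothetical block of the kind Claude produces when it wants to use a tool.
tool_use = {"type": "tool_use", "id": "toolu_example", "name": "get_repos", "input": {}}

tool_result = handle_tool_use(tool_use, fake_call_tool)
print(tool_result["content"])  # prints ran get_repos
```

Without MCP, the tool_use and tool_result blocks would look the same. The only change is that call_tool would have to dispatch to functions you wrote yourself.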

The benefit is clear: instead of maintaining a complex set of integrations yourself, you can rely on MCP Servers to do the heavy lifting of connecting to external services.