The MCP client is the communication bridge between your server and MCP servers. It's your access point to all the tools an MCP server provides, and it handles the message exchange and protocol details so your application doesn't have to.

Transport Agnostic Communication

One of MCP's key strengths is that it is transport agnostic: the client and server exchange the same messages no matter which channel carries them, so you can pick the one that fits your setup.

[Figure: Our server holds the MCP client, which talks both ways over standard input/output with a GitHub MCP server running locally.]

The most common setup runs both the MCP client and the MCP server on the same machine, communicating through standard input/output. You can also connect them over:

  • HTTP
  • WebSockets
  • Various other network protocols

[Figure: Our server contains the MCP client, which talks both ways with an MCP server for GitHub over WebSockets.]
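To see what transport agnostic means in practice, here's a minimal sketch in which the same client function works over two different transports. MCP messages are JSON-RPC 2.0, and the standard input/output transport sends one JSON message per line to a server running as a child process. The classes StdioTransport and InProcessTransport, the ping helper, and the toy server are all hypothetical names made up for this example, not part of any MCP SDK, and the sketch skips the initialization handshake that a real session performs first.

```python
import json
import subprocess
import sys

# Hypothetical toy server: answers every request with an empty result.
TOY_SERVER = """
import json, sys
for line in sys.stdin:
    request = json.loads(line)
    reply = {"jsonrpc": "2.0", "id": request["id"], "result": {}}
    print(json.dumps(reply), flush=True)
"""


class StdioTransport:
    """Hypothetical: talks to a child process, one JSON message per line."""

    def __init__(self, command):
        self.proc = subprocess.Popen(
            command, stdin=subprocess.PIPE, stdout=subprocess.PIPE, text=True
        )

    def request(self, message):
        self.proc.stdin.write(json.dumps(message) + "\n")
        self.proc.stdin.flush()
        return json.loads(self.proc.stdout.readline())

    def close(self):
        self.proc.stdin.close()  # end of input makes the toy server exit
        self.proc.wait()
        self.proc.stdout.close()


class InProcessTransport:
    """Hypothetical stand-in for a network transport such as HTTP."""

    def request(self, message):
        return {"jsonrpc": "2.0", "id": message["id"], "result": {}}


def ping(transport):
    # This code never needs to know how the message actually travels.
    reply = transport.request({"jsonrpc": "2.0", "id": 1, "method": "ping"})
    return reply["result"]


stdio = StdioTransport([sys.executable, "-c", TOY_SERVER])
stdio_result = ping(stdio)
stdio.close()

in_process_result = ping(InProcessTransport())
print(stdio_result, in_process_result)  # {} {}
```

Because ping only depends on a request method, switching transports means passing in a different object; the messages themselves stay the same.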

MCP Message Types

Once connected, the client and server exchange specific message types defined in the MCP specification. The main ones you'll work with are two request/result pairs: one for discovering tools and one for running them.

[Figure: The MCP client in our server sends a ListToolsRequest to a GitHub MCP server, which replies with a ListToolsResult.]

ListToolsRequest/ListToolsResult: The client asks the server "What tools do you provide?" and gets back a list of available tools, each with a name and a schema describing its arguments.
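Here's a rough sketch of what this pair looks like on the wire. In the MCP specification the request uses the JSON-RPC method tools/list, and each returned tool carries an inputSchema written in JSON Schema. The list_repositories tool, its visibility argument, and the read_tools helper are hypothetical; a real GitHub MCP server may name its tools differently.

```python
import json

# ListToolsRequest: the method name, an id, and params with the _meta fields.
list_tools_request = {
    "jsonrpc": "2.0",
    "id": 1,
    "method": "tools/list",
    "params": {
        "_meta": {
            "io.modelcontextprotocol/protocolVersion": "2026-07-28",
            "io.modelcontextprotocol/clientInfo": {
                "name": "ExampleClient",
                "version": "1.0.0",
            },
            "io.modelcontextprotocol/clientCapabilities": {},
        }
    },
}

# ListToolsResult: the tool below is a hypothetical example.
raw_reply = """
{
  "jsonrpc": "2.0",
  "id": 1,
  "result": {
    "resultType": "complete",
    "tools": [
      {
        "name": "list_repositories",
        "description": "List the current user's repositories",
        "inputSchema": {
          "type": "object",
          "properties": {"visibility": {"type": "string"}}
        }
      }
    ]
  }
}
"""


def read_tools(request, raw):
    """Hypothetical helper: parse the reply and return its list of tools."""
    reply = json.loads(raw)
    # The id ties a reply to the request that caused it.
    if reply["id"] != request["id"]:
        raise ValueError("reply does not match request")
    return reply["result"]["tools"]


tools = read_tools(list_tools_request, raw_reply)
tool_names = [tool["name"] for tool in tools]
print(tool_names)  # ['list_repositories']
```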

[Figure: Our server holds the MCP client, which sends a CallToolRequest to an MCP server for GitHub and gets back a CallToolResult.]

CallToolRequest/CallToolResult: The client asks the server to run a specific tool with given arguments, then receives the results.
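A minimal sketch of building this request and reading its result might look like the following. The JSON-RPC method tools/call, the _meta, name and arguments parameters, and the resultType, content and isError result fields come from the MCP specification. The helper functions, the list_repositories tool, and the repository names are hypothetical placeholders.

```python
def make_call_tool_request(request_id, name, arguments):
    """Hypothetical helper: build a CallToolRequest message."""
    return {
        "jsonrpc": "2.0",
        "id": request_id,
        "method": "tools/call",
        "params": {
            "_meta": {
                "io.modelcontextprotocol/protocolVersion": "2026-07-28",
                "io.modelcontextprotocol/clientInfo": {
                    "name": "ExampleClient",
                    "version": "1.0.0",
                },
                "io.modelcontextprotocol/clientCapabilities": {},
            },
            "name": name,
            "arguments": arguments,
        },
    }


def text_of(result):
    """Hypothetical helper: join the text blocks of a CallToolResult."""
    text = "\n".join(
        block["text"] for block in result["content"] if block["type"] == "text"
    )
    # isError is optional; when true, the content describes a tool failure.
    if result.get("isError", False):
        raise RuntimeError(text)
    return text


# Hypothetical tool name and arguments.
request = make_call_tool_request(2, "list_repositories", {"visibility": "public"})

# Placeholder result, standing in for what the server would send back.
result = {
    "resultType": "complete",
    "content": [{"type": "text", "text": "repo-a, repo-b"}],
    "isError": False,
}

output = text_of(result)
print(output)  # repo-a, repo-b
```

This sketch raises an exception on a failed tool call to keep things short. In an application you'd more likely pass the error text along to Claude so it can adjust and try again.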

How It All Works Together

Here's a complete example of how a user query flows through the entire system: from your server to Claude, through the MCP client and MCP server to an external service like GitHub, and back again.

Let's say a user asks "What repositories do I have?" Here's the step-by-step flow:

  1. User Query: The user submits their question to your server
  2. Tool Discovery: Your server needs to know what tools are available to send to Claude
  3. List Tools Exchange: Your server asks the MCP client for available tools
  4. MCP Communication: The MCP client sends a ListToolsRequest to the MCP server and receives a ListToolsResult
  5. Claude Request: Your server sends the user's query plus the available tools to Claude
  6. Tool Use Decision: Claude decides it needs a tool to answer the question and replies with the tool's name and arguments
  7. Tool Execution Request: Your server asks the MCP client to run the tool Claude specified
  8. External API Call: The MCP client sends a CallToolRequest to the MCP server, which makes the actual GitHub API call
  9. Results Flow Back: GitHub responds with repository data, which the MCP server returns to the MCP client as a CallToolResult, and the client hands it to your server
  10. Tool Result to Claude: Your server sends the tool results back to Claude
  11. Final Response: Claude formulates a final answer using the repository data
  12. User Gets Answer: Your server delivers Claude's response back to the user

[Figure: Sequence diagram of the flow described above, between the user, our server, the MCP client, the MCP server, Claude, and GitHub.]
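The twelve steps above can be sketched as a single runnable program. Everything external is faked so it runs offline: fake_github_repos, FakeMCPServer, MCPClient, fake_claude, the list_repositories tool, and the repository names are all hypothetical. The message shapes passed to fake_claude (tool_use and tool_result blocks, stop_reason, input_schema) are modeled on Anthropic's Messages API, but treat this as an outline of the control flow rather than working integration code.

```python
def fake_github_repos():
    return ["repo-a", "repo-b"]  # placeholder data, not a real API call


class FakeMCPServer:
    """Hypothetical in-process stand-in for a GitHub MCP server."""

    def handle(self, method, params):
        if method == "tools/list":
            return {"tools": [{
                "name": "list_repositories",
                "description": "List the current user's repositories",
                "inputSchema": {"type": "object", "properties": {}},
            }]}
        if method == "tools/call":
            text = ", ".join(fake_github_repos())  # step 8: call GitHub
            return {"content": [{"type": "text", "text": text}]}
        raise ValueError(f"unknown method: {method}")


class MCPClient:
    """Hypothetical client that hides the protocol from your server."""

    def __init__(self, server):
        self.server = server

    def list_tools(self):
        return self.server.handle("tools/list", {})["tools"]  # step 4

    def call_tool(self, name, arguments):
        params = {"name": name, "arguments": arguments}
        return self.server.handle("tools/call", params)  # steps 8-9


def fake_claude(messages, tools):
    """Hypothetical model: asks for a tool first, then answers."""
    last = messages[-1]["content"]
    if isinstance(last, str):  # step 6: decide to use a tool
        call = {"type": "tool_use", "id": "call_1",
                "name": tools[0]["name"], "input": {}}
        return {"stop_reason": "tool_use", "content": [call]}
    text = f"Your repositories: {last[0]['content']}"  # step 11
    return {"stop_reason": "end_turn",
            "content": [{"type": "text", "text": text}]}


def answer(query, client):
    # Steps 2-4: discover tools and rename inputSchema to input_schema.
    tools = [{"name": t["name"], "description": t["description"],
              "input_schema": t["inputSchema"]} for t in client.list_tools()]
    messages = [{"role": "user", "content": query}]
    while True:
        reply = fake_claude(messages, tools)  # steps 5 and 10
        if reply["stop_reason"] != "tool_use":  # step 12
            return "".join(b["text"] for b in reply["content"]
                           if b["type"] == "text")
        messages.append({"role": "assistant", "content": reply["content"]})
        results = []
        for block in reply["content"]:
            if block["type"] == "tool_use":  # step 7
                result = client.call_tool(block["name"], block["input"])
                text = "".join(c["text"] for c in result["content"]
                               if c["type"] == "text")
                results.append({"type": "tool_result",
                                "tool_use_id": block["id"], "content": text})
        messages.append({"role": "user", "content": results})


final = answer("What repositories do I have?", MCPClient(FakeMCPServer()))  # step 1
print(final)  # Your repositories: repo-a, repo-b
```

The loop matters because Claude may need more than one round of tool calls before it has enough information to answer. Notice that answer never touches GitHub or the protocol directly; it only calls list_tools and call_tool.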

Yes, this flow involves many steps, but each component has a clear responsibility. The MCP client hides the details of talking to MCP servers, so you can focus on your application logic while still getting access to external tools and data sources.

Keep this flow in mind: you'll see all of these pieces again when you build your own MCP clients and servers in the upcoming sections.