Now that we've built our MCP server, let's review the three core server primitives and when to use each one. The key insight is that each primitive has a different controller: the model, your application, or the user.
Tools: Model-Controlled
Tools are controlled by the model. Claude decides when to call these functions and which arguments to pass, your application forwards each call to the server, and Claude uses the results directly to accomplish its task.
Use tools to give Claude additional capabilities it can invoke autonomously. When you ask Claude to "calculate the square root of 3 using JavaScript," it's Claude that decides to run the calculation with a JavaScript execution tool.
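Here's a minimal sketch of that control flow, assuming a plain Python `square_root` tool in place of a JavaScript executor. The names `fake_model`, `handle_tools_call`, `run_turn`, and `square_root` are hypothetical, and the model is simulated so the example runs offline. Only the `tools/call` request and result shapes come from the MCP protocol.

```python
import math


def square_root(value: float) -> float:
    """Hypothetical tool exposed by the server."""
    return math.sqrt(value)


# Server-side registry mapping tool names to functions.
TOOLS = {"square_root": square_root}


def fake_model(question: str) -> dict:
    """Hypothetical stand-in for Claude: it picks the tool and the arguments."""
    if "square root of 3" in question:
        return {"type": "tool_use", "name": "square_root", "input": {"value": 3}}
    return {"type": "text", "text": "No tool needed."}


def handle_tools_call(request: dict) -> dict:
    """Simulated server: run the named tool and wrap its output as text content."""
    params = request["params"]
    output = TOOLS[params["name"]](**params["arguments"])
    return {
        "jsonrpc": "2.0",
        "id": request["id"],
        "result": {"content": [{"type": "text", "text": str(output)}]},
    }


def run_turn(question: str) -> str:
    """The app only relays the model's decision; it never picks a tool itself."""
    reply = fake_model(question)
    if reply["type"] != "tool_use":
        return reply["text"]
    response = handle_tools_call({
        "jsonrpc": "2.0",
        "id": 1,
        "method": "tools/call",
        "params": {"name": reply["name"], "arguments": reply["input"]},
    })
    # A real app would send this result back to the model for a final answer.
    return response["result"]["content"][0]["text"]


print(run_turn("calculate the square root of 3"))  # 1.7320508075688772
print(run_turn("say hello"))  # No tool needed.
```

Notice that `run_turn` only checks whether the model requested a tool. Which tool runs, and with what input, is the model's choice.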
Resources: App-Controlled
Resources are controlled by your application code. Your app decides when to fetch resource data and how to use it, typically to populate UI elements or to add context to conversations.
In our project, we used resources in two ways:
- Fetching data to populate autocomplete options in the UI
- Retrieving content to augment prompts with additional context
Think of the "Add from Google Drive" feature in Claude's interface - the application code determines which documents to show and handles injecting their content into the chat context.
Prompts: User-Controlled
Prompts are triggered by user actions. Users decide when to run these predefined workflows through UI interactions like button clicks, menu selections, or slash commands.
Use prompts for workflows that users run on demand. In Claude's interface, the workflow buttons below the chat input are examples of prompts: predefined, optimized workflows that users can start with a single click.
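As a rough sketch, here's how a slash command could trigger a prompt. The `summarize` prompt, its `doc_id` argument, the template wording, and the function names are all hypothetical. The `messages` structure follows the shape of an MCP `prompts/get` result.

```python
def summarize(doc_id: str) -> str:
    """Hypothetical prompt template, written and tuned by the server author."""
    return f"Summarize the document '{doc_id}' in three bullet points."


# Server-side registry mapping prompt names to templates.
PROMPTS = {"summarize": summarize}


def get_prompt(name: str, arguments: dict) -> dict:
    """Simulated server: fill in the template and return chat messages."""
    text = PROMPTS[name](**arguments)
    return {"messages": [{"role": "user", "content": {"type": "text", "text": text}}]}


def handle_input(user_input: str) -> list:
    """Fetch a prompt only when the user explicitly types a slash command."""
    if not user_input.startswith("/"):
        return [{"role": "user", "content": {"type": "text", "text": user_input}}]
    # Assumption: every command takes a single doc_id argument.
    name, _, doc_id = user_input[1:].partition(" ")
    return get_prompt(name, {"doc_id": doc_id})["messages"]


messages = handle_input("/summarize plan.md")
print(messages[0]["content"]["text"])
# Summarize the document 'plan.md' in three bullet points.
```

A button or menu item would work the same way: its click handler calls `get_prompt`, and the app sends the resulting messages to Claude.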
Choosing the Right Primitive
Here's a quick decision guide:
- Need to give Claude new capabilities? Use tools
- Need to get data into your app for UI or context? Use resources
- Want to create predefined workflows for users? Use prompts
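One way to make this guide concrete is to pair each answer with the MCP methods a client uses to discover and invoke that primitive. The method names come from the protocol, while the `Primitive` type, the `GUIDE` table, and its keys are hypothetical labels for this sketch.

```python
from typing import NamedTuple


class Primitive(NamedTuple):
    """Hypothetical summary record for one server primitive."""
    name: str
    controller: str   # Who decides when the primitive is used.
    list_method: str  # Method for discovering what the server offers.
    use_method: str   # Method for using one item.


# Hypothetical keys that mirror the three questions in the decision guide.
GUIDE = {
    "capability": Primitive("tools", "model", "tools/list", "tools/call"),
    "data": Primitive("resources", "app", "resources/list", "resources/read"),
    "workflow": Primitive("prompts", "user", "prompts/list", "prompts/get"),
}

for need, p in GUIDE.items():
    print(f"{need}: use {p.name} ({p.controller}-controlled) via {p.use_method}")
```

In all three cases, your client is the one that sends the request. What differs is whose decision causes it to be sent.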
You can see all three primitives in action in Claude's official interface: the workflow buttons demonstrate prompts, the Google Drive integration demonstrates resources, and code execution and calculations rely on tools behind the scenes.
Treat these as high-level guidelines for choosing the right primitive for your use case. Each one serves a different audience: tools serve the model, resources serve your app, and prompts serve your users.