The final step in building our MCP client is adding prompt support. With it, the client can list every prompt the server offers and retrieve a specific prompt with its variables filled in.

Implementing List Prompts

The list_prompts method is straightforward. It calls the session's list_prompts method and returns the prompts from the result:

```python
from mcp import types

async def list_prompts(self) -> list[types.Prompt]:
    # Ask the server for its prompts and unwrap the list from the result.
    result = await self.session().list_prompts()
    return result.prompts
```
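
To see what a caller can do with that list, here is a minimal sketch that runs the method without a live server. FakeSession, the simplified Prompt and PromptArgument classes, the MCPClient wrapper, the describe helper, and the description text are all hypothetical stand-ins, not the SDK's definitions.

```python
import asyncio
from dataclasses import dataclass, field
from types import SimpleNamespace


# Hypothetical, simplified stand-ins for the SDK's prompt types.
@dataclass
class PromptArgument:
    name: str


@dataclass
class Prompt:
    name: str
    description: str
    arguments: list[PromptArgument] = field(default_factory=list)


class FakeSession:
    """Hypothetical session that returns one hard-coded prompt."""

    async def list_prompts(self):
        prompt = Prompt("format", "Reformat a document", [PromptArgument("doc_id")])
        return SimpleNamespace(prompts=[prompt])


class MCPClient:
    """Hypothetical wrapper holding only what list_prompts needs."""

    def __init__(self, session):
        self._session = session

    def session(self):
        return self._session

    async def list_prompts(self) -> list[Prompt]:
        result = await self.session().list_prompts()
        return result.prompts


def describe(prompt: Prompt) -> str:
    """Hypothetical helper: render a prompt as a one-line usage string."""
    args = "".join(f" <{arg.name}>" for arg in prompt.arguments)
    return f"/{prompt.name}{args}: {prompt.description}"


prompts = asyncio.run(MCPClient(FakeSession()).list_prompts())
for prompt in prompts:
    print(describe(prompt))  # /format <doc_id>: Reformat a document
```

Each entry describes a prompt rather than containing its messages, which is enough to build a menu of commands.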

Getting Individual Prompts

The get_prompt method also sends the values used for variable interpolation. When you request a prompt, you provide a dictionary of arguments, and the server passes them to the prompt function as keyword arguments:

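```python
from mcp import types

async def get_prompt(self, prompt_name: str, args: dict[str, str]) -> list[types.PromptMessage]:
    # The server fills in the prompt with args and returns the finished messages.
    result = await self.session().get_prompt(prompt_name, args)
    return result.messages
```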

For example, if your server has a format_document prompt that expects a doc_id parameter, the arguments dictionary would be {"doc_id": "plan.md"}. The server interpolates that value into the prompt template.
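
A minimal sketch of that round trip, assuming a hypothetical FakeSession in place of a real server connection. The prompt wording and the plain-dictionary message shape are made up for illustration; the point is how the arguments dictionary turns into keyword arguments.

```python
import asyncio
from types import SimpleNamespace


def format_document(doc_id: str) -> list[dict[str, str]]:
    # Hypothetical prompt wording; doc_id is interpolated by the f-string.
    return [{"role": "user", "content": f"Reformat the document with ID {doc_id}."}]


class FakeSession:
    """Hypothetical session that plays the server's role in-process."""

    prompts = {"format_document": format_document}

    async def get_prompt(self, name: str, arguments: dict[str, str]):
        # ** unpacks {"doc_id": "plan.md"} into format_document(doc_id="plan.md").
        messages = self.prompts[name](**arguments)
        return SimpleNamespace(messages=messages)


async def main() -> list[dict[str, str]]:
    result = await FakeSession().get_prompt("format_document", {"doc_id": "plan.md"})
    return result.messages


messages = asyncio.run(main())
print(messages[0]["content"])  # Reformat the document with ID plan.md.
```

Because the dictionary keys become parameter names, they have to match the prompt function's signature. In this sketch, a key such as "document" would raise a TypeError.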

Testing Prompts in Action

Once both methods are implemented, you can test prompts through the CLI. When you type a slash (/), the available prompts appear as commands. Selecting one, such as "format", asks you to choose from the available documents.

[Figure: The CLI after typing "/format plan.md", showing a dropdown of available documents (deposition.md, report.pdf, financials.docx, outlook.pdf, plan.md, and spec.txt) with plan.md highlighted.]
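
One way this slash-command behavior could work is sketched here. The complete and parse_command helpers and the prefix-matching rule are hypothetical rather than the CLI's actual code, and the sketch assumes every prompt takes a single doc_id argument.

```python
# Hard-coded for illustration; a real client would fetch both lists from the server.
PROMPT_NAMES = ["format"]
DOCUMENTS = [
    "deposition.md", "report.pdf", "financials.docx",
    "outlook.pdf", "plan.md", "spec.txt",
]


def complete(text: str) -> list[str]:
    """Hypothetical helper: suggest completions for the text typed so far."""
    if not text.startswith("/"):
        return []
    command, space, partial = text[1:].partition(" ")
    if not space:
        # Still typing the command, so suggest prompt names.
        return [f"/{name}" for name in PROMPT_NAMES if name.startswith(command)]
    if command not in PROMPT_NAMES:
        return []
    # Command chosen, so suggest documents matching the typed prefix.
    return [doc for doc in DOCUMENTS if doc.startswith(partial)]


def parse_command(text: str) -> tuple[str, dict[str, str]]:
    """Hypothetical helper: split a command into get_prompt's two arguments."""
    # Assumption: the text after the command is always the doc_id.
    name, _, doc_id = text[1:].partition(" ")
    return name, {"doc_id": doc_id.strip()}


print(complete("/"))                     # ['/format']
print(complete("/format p"))             # ['plan.md']
print(parse_command("/format plan.md"))  # ('format', {'doc_id': 'plan.md'})
```

The tuple from parse_command lines up with the prompt_name and args parameters of get_prompt.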

After you select a document, the client sends the complete prompt to Claude. Claude receives both the formatting instructions and the document ID, then uses the available tools to fetch and process the content.
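
Before the messages reach Claude, the client likely has to convert them into the role-and-content dictionaries a chat request uses. This is a minimal sketch of that step, assuming text-only content. The simplified TextContent and PromptMessage classes, the to_claude_messages helper, and the message text are hypothetical.

```python
from dataclasses import dataclass


# Hypothetical, simplified stand-ins for the messages get_prompt returns.
@dataclass
class TextContent:
    text: str
    type: str = "text"


@dataclass
class PromptMessage:
    role: str  # "user" or "assistant"
    content: TextContent


def to_claude_messages(messages: list[PromptMessage]) -> list[dict]:
    """Hypothetical helper: convert prompt messages into request dictionaries."""
    converted = []
    for message in messages:
        # Assumption: only text is supported, so reject other content types.
        if message.content.type != "text":
            raise ValueError(f"Unsupported content type: {message.content.type}")
        block = {"type": "text", "text": message.content.text}
        converted.append({"role": message.role, "content": [block]})
    return converted


prompt_messages = [
    PromptMessage("user", TextContent("Reformat the document with ID plan.md."))
]
request_messages = to_claude_messages(prompt_messages)
print(request_messages)
```

The converted message carries the document ID, not the document itself, which is why Claude still needs a tool call to read the content.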

How Prompts Work

[Figure: A slide explaining that prompts define a set of user and assistant messages clients can use and should be high quality, well-tested, and relevant to the MCP's purpose, alongside an MCP server code snippet that defines a "format" prompt with the @mcp.prompt decorator.]

Prompts define a set of user and assistant messages that clients can use. They should be high-quality, well-tested, and relevant to your MCP server's purpose. The workflow is:

  • Write and evaluate a prompt relevant to your server's functionality
  • Define the prompt in your MCP server using the @mcp.prompt decorator
  • Clients can request the prompt at any time
  • Arguments provided by the client become keyword arguments in your prompt function
  • The function returns formatted messages ready for the AI model
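
The steps above can be sketched with a toy registry that mimics what a prompt decorator needs to do. ToyServer, its method signatures, and the message wording are hypothetical; this is a stand-in for the idea behind @mcp.prompt, not the SDK's implementation.

```python
import inspect
from collections.abc import Callable

Message = dict[str, str]


class ToyServer:
    """Hypothetical stand-in for an MCP server's prompt registry."""

    def __init__(self) -> None:
        self._prompts: dict[str, Callable[..., list[Message]]] = {}

    def prompt(self, name: str):
        """Return a decorator that registers a function under the given name."""
        def register(fn: Callable[..., list[Message]]):
            self._prompts[name] = fn
            return fn
        return register

    def list_prompts(self) -> dict[str, list[str]]:
        # Report each prompt's argument names, read from its function signature.
        return {
            name: list(inspect.signature(fn).parameters)
            for name, fn in self._prompts.items()
        }

    def get_prompt(self, name: str, args: dict[str, str]) -> list[Message]:
        # Client arguments become keyword arguments.
        return self._prompts[name](**args)


server = ToyServer()


@server.prompt(name="format")
def format_document(doc_id: str) -> list[Message]:
    # Hypothetical wording, showing both message roles.
    return [
        {"role": "user", "content": f"Reformat the document with ID {doc_id}."},
        {"role": "assistant", "content": f"I'll start by reading {doc_id}."},
    ]


print(server.list_prompts())  # {'format': ['doc_id']}
messages = server.get_prompt("format", {"doc_id": "plan.md"})
print(messages[1]["content"])  # I'll start by reading plan.md.
```

In this sketch, clients request the prompt by its registered name ("format"), which does not have to match the function name (format_document).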

The result is a set of reusable, parameterized prompts: the instructions stay the same on every request, and only the variables change. This is especially useful for complex workflows, where the AI needs properly structured instructions every time.