When building MCP servers, you need a way to test your functionality without connecting to a full application. The Python MCP SDK includes a built-in browser-based inspector that lets you debug and test your server in real-time.

Starting the Inspector

First, make sure your Python environment is activated (check your project's README for the exact command). The inspector itself runs on Node.js, so you also need Node.js 22.19 or later. Then start the inspector with:

mcp dev mcp_server.py

This launches the MCP Inspector and prints a local URL that begins with http://127.0.0.1:6274. If the page doesn't open on its own, copy the full URL, including anything after the port number, into your browser.
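
If the command fails, one of the two prerequisites may be missing. The following is a minimal sketch of a check for both, assuming the mcp command is on your PATH once the environment is active and that node --version prints a string like v22.19.0. The helper names meets_minimum and preflight are hypothetical and are not part of the SDK.

```python
import shutil
import subprocess

# Minimum Node.js version for the inspector, as (major, minor).
MIN_NODE = (22, 19)


def meets_minimum(version_text: str, minimum: tuple = MIN_NODE) -> bool:
    """Hypothetical helper: compare a string like 'v22.19.0' to a minimum."""
    major, minor = version_text.strip().lstrip("v").split(".")[:2]
    # Compare integers, not strings, so that 22.9 sorts below 22.19.
    return (int(major), int(minor)) >= minimum


def preflight() -> list:
    """Hypothetical helper: return a list of problems (empty if none found)."""
    problems = []
    # Assumption: an active environment puts the mcp command on PATH.
    if shutil.which("mcp") is None:
        problems.append("mcp not found: is your Python environment active?")
    node = shutil.which("node")
    if node is None:
        problems.append("node not found: install Node.js 22.19 or later")
    else:
        result = subprocess.run(
            [node, "--version"], capture_output=True, text=True, check=True
        )
        if not meets_minimum(result.stdout):
            problems.append(f"Node.js {result.stdout.strip()} is too old")
    return problems


if __name__ == "__main__":
    for message in preflight() or ["Ready to run: mcp dev mcp_server.py"]:
        print(message)
```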

Using the Inspector Interface

These steps follow version 2 of the inspector. The video and the picture below show version 1, so the layout and some button labels will differ from what you see. Look for these key elements:

  • A switch on your server's card, which connects to the server
  • Tabs for Tools, Prompts, and Resources, which appear once you're connected
  • A panel that lists your tools and lets you test them

First, turn on the switch to start your server and connect to it. You'll see its status change from "Disconnected" to "Connected".

Testing Your Tools

Open the Tools tab to see every tool your server exposes. Selecting a tool shows its details and its input fields.

[Picture: MCP Inspector with the Tools tab open, listing the read_doc_contents and edit_document tools and showing the read_doc_contents panel with a doc_id input field and a Run Tool button]
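
The input fields come from the tool's definition: in MCP, each tool a server lists carries a name and an inputSchema written in JSON Schema. The sketch below shows roughly how such a schema can map to form fields; it is not the inspector's actual code. The tool name and doc_id come from the picture, the descriptions and the doc_id type come from the course's tool definition, and the form_fields helper is hypothetical.

```python
# Definition shaped like one entry of an MCP tools/list result.
READ_TOOL = {
    "name": "read_doc_contents",
    "description": "Read the contents of a document and return it as a string.",
    "inputSchema": {
        "type": "object",
        "properties": {
            "doc_id": {"type": "string", "description": "Id of the document to read"}
        },
        "required": ["doc_id"],
    },
}


def form_fields(tool: dict) -> list:
    """Hypothetical helper: return (name, type, required) for each input."""
    schema = tool["inputSchema"]
    required = set(schema.get("required", []))
    return [
        # A property with no declared type is shown as "any".
        (name, spec.get("type", "any"), name in required)
        for name, spec in schema.get("properties", {}).items()
    ]


print(form_fields(READ_TOOL))  # [('doc_id', 'string', True)]
```

If a field is missing or has the wrong type in the inspector, the tool's schema is a sensible first place to look.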

For example, to test a document reading tool:

  1. Select the read_doc_contents tool
  2. Enter a document ID (like "deposition.md")
  3. Click Execute Tool
  4. Check that the call succeeded and that the output matches what you expect

The inspector shows both the success status and the returned data, so you can confirm that your tool ran and that it produced the right result.
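
Status and data map to two parts of an MCP tool result: the isError flag and the content list. Here is a simplified sketch of how a tool call could produce that result. In a real server the SDK does this wrapping for you, so the call_tool helper, the sample document text, and the error message are all hypothetical stand-ins.

```python
import json

# Hypothetical in-memory document store with placeholder text.
DOCS = {"deposition.md": "Sample deposition text."}


def read_doc_contents(doc_id: str) -> str:
    """Assumed tool body: return a document's text or raise if it is unknown."""
    if doc_id not in DOCS:
        raise ValueError(f"Document {doc_id} not found")
    return DOCS[doc_id]


TOOLS = {"read_doc_contents": read_doc_contents}


def call_tool(params: dict) -> dict:
    """Hypothetical dispatcher: run a tool and wrap the outcome as a result."""
    tool = TOOLS[params["name"]]
    try:
        text, is_error = tool(**params.get("arguments", {})), False
    except ValueError as exc:
        # Report the failure inside the result instead of crashing the server.
        text, is_error = str(exc), True
    return {"content": [{"type": "text", "text": text}], "isError": is_error}


# One ID that exists and one (hypothetical) ID that does not.
for doc_id in ("deposition.md", "missing.md"):
    params = {"name": "read_doc_contents", "arguments": {"doc_id": doc_id}}
    print(json.dumps(call_tool(params), indent=2))
```

A successful status only means the tool didn't report an error, which is why it's worth reading the returned text as well.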

Testing Tool Interactions

You can call several tools in sequence to verify multi-step workflows. For instance, after modifying a document with the edit tool, run the read tool right away to confirm the change was applied.

While you stay connected, the same running server handles every tool call, so its state carries over from one call to the next. Edits persist, and you can check how your tools work together end to end.
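
The edit-then-read check can be sketched with plain functions, leaving out the SDK's tool registration. As in the course's server, documents are kept in an in-memory dictionary and the edit tool takes old_str and new_str; the sample text is a placeholder.

```python
# Documents live in memory for as long as the server process runs.
DOCS = {"deposition.md": "Status: draft"}  # placeholder text


def read_doc_contents(doc_id: str) -> str:
    """Return the current text of a document."""
    return DOCS[doc_id]


def edit_document(doc_id: str, old_str: str, new_str: str) -> None:
    """Replace old_str with new_str."""
    DOCS[doc_id] = DOCS[doc_id].replace(old_str, new_str)


before = read_doc_contents("deposition.md")
edit_document("deposition.md", "draft", "final")
# Both tools share DOCS, so the second read sees the edit.
after = read_doc_contents("deposition.md")

print(before)  # Status: draft
print(after)   # Status: final
```

With in-memory storage like this, restarting the server resets the documents to their original text, which gives you a clean starting point for the next test.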

Development Workflow

The MCP Inspector fits directly into your development loop. Instead of writing separate test scripts or connecting to a full application, you can:

  • Quickly iterate on tool implementations
  • Test edge cases and error conditions
  • Verify tool interactions and state management
  • Debug issues in real time
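
As an example of edge cases worth typing into the inspector, consider an edit tool built on string replacement. The sketch below guards against three inputs that would otherwise raise an unhelpful error or silently do the wrong thing. The parameter names and the not-found message match the course's edit_document tool; the other error messages and the sample text are this example's own, not a required design.

```python
DOCS = {"deposition.md": "Status: draft"}  # placeholder text


def edit_document(doc_id: str, old_str: str, new_str: str) -> str:
    """Example tool body with explicit checks for bad input."""
    if doc_id not in DOCS:
        raise ValueError(f"Doc with id {doc_id} not found")
    if not old_str:
        # str.replace("", x) would insert x around every character.
        raise ValueError("old_str must not be empty")
    if old_str not in DOCS[doc_id]:
        # str.replace would change nothing and raise no error.
        raise ValueError("old_str does not appear in the document")
    DOCS[doc_id] = DOCS[doc_id].replace(old_str, new_str)
    return DOCS[doc_id]


# Hypothetical inputs to try: unknown ID, empty search text, absent search text.
EDGE_CASES = [
    ("missing.md", "draft", "final"),
    ("deposition.md", "", "final"),
    ("deposition.md", "approved", "final"),
]

errors = []
for case in EDGE_CASES:
    try:
        edit_document(*case)
    except ValueError as exc:
        errors.append(str(exc))
        print(f"{case}: {exc}")
```

After each rejected call, reading the document again should show that its text is unchanged.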

This immediate feedback shortens each change-and-test cycle and helps you catch bugs early, before your server is connected to a real application.